# Work with Claude Tag
Source: https://claude.com/docs/claude-tag/overview

Claude Tag puts Claude in your Slack channels with admin-governed access. See what to hand it, how setup works, and where to start as an admin or end user.

Tag @Claude in. Get results back in the thread.

Anyone in a Slack channel can tag Claude into a problem and hand it work: reproduce a bug and open a pull request, turn a decision thread into a doc, assemble the state of a project. It posts a checklist in the thread as it goes, and the whole exchange stays visible to the channel.

* [I'm setting it up →](/docs/claude-tag/admins/setup-overview)
* [Use it in your channel ↓](#put-claude-tag-to-work)

\# platform-eng
38 members



Dana2:14 PMcheckout has felt slow all morning — anyone else seeing it?



Leo2:15 PMsame. @Claude can you investigate? Compare latency against this morning's deploy and find what's causing it.

![](https://mintcdn.com/claude-ai/5JFKyLlO7sHMMf5J/images/claude-tag/logo/clay-spark.svg?fit=max\&auto=format\&n=5JFKyLlO7sHMMf5J\&q=85\&s=032101c39ca3b1af9f72fc4af8e60d12)

ClaudeAPP2:15 PMOn it. I'll compare latency before and after the deploy, track down the cause, and report back here.

Done: Pulled p99 latency from Datadog
Done: Diffed deploy 4f2c1 against main
Done: Reproduced the slow query locally
In progress: Opening a pull request with the fix…

## Plans that include Claude Tag

[Claude Tag](https://claude.com/product/tag) is available on Team and Enterprise plans, on Anthropic's first-party service. It isn't available on individual plans (Free, Pro, Max, or Ultra), or for third-party deployments. To use it, your organization pairs its Slack workspace with its Claude organization; see [the setup overview](/docs/claude-tag/admins/setup-overview) for the full prerequisites.
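
The three conditions in that paragraph can be read as a checklist. This is a minimal sketch for reasoning about eligibility, not a Claude Tag API: the function name, parameters, and messages are hypothetical, and it covers only the conditions named here, not the full prerequisites.

```python
# Plans that include Claude Tag, per the paragraph above.
SUPPORTED_PLANS = {"Team", "Enterprise"}


def unmet_conditions(plan: str, first_party: bool, workspace_paired: bool) -> list[str]:
    """Hypothetical helper: list the conditions an organization hasn't met yet."""
    unmet = []
    if plan not in SUPPORTED_PLANS:
        unmet.append("use a Team or Enterprise plan")
    if not first_party:
        unmet.append("use Anthropic's first-party service")
    if not workspace_paired:
        unmet.append("pair the Slack workspace")
    return unmet


# A Team organization that hasn't paired Slack yet has one condition left.
print(unmet_conditions("Team", first_party=True, workspace_paired=False))
# ['pair the Slack workspace']
```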

If you're choosing between Claude products for Slack-shaped work, [how Claude Tag differs from Cowork and Claude Code](/docs/claude-tag/concepts/how-it-works#how-claude-tag-differs-from-cowork-and-claude-code) compares them directly: team work in shared channels is Claude Tag; personal work on your own files is Cowork or Claude Code.

### Who needs a Claude seat

Slack users don't each need a Claude seat to work with Claude in channels.

* **In channels**: by default, anyone in the paired Slack workspace can tag `@Claude` in a channel, and an Owner can [restrict who can use Claude](/docs/claude-tag/admins/restrict-access#restrict-who-can-use-claude) to people in your Claude organization or, on Enterprise, to specific roles. Channel work bills by usage to your organization's usage balance, under a [spend limit](/docs/claude-tag/admins/set-spend-limit) an Owner sets.
* **In group DMs**: the same restriction on who can use Claude applies, and the work bills to your organization's usage balance. See [Group DMs](/docs/claude-tag/admins/restrict-access#group-dms).
* **In one-to-one DMs**: a DM from a member who has connected a Claude account runs on that account and bills to that person's seat. For the DM to work, that person needs either a seat that includes Claude Code or, on the Enterprise plan, Cowork access on a **Standard** seat or a usage-based **Chat** seat. A [DM from a member who hasn't connected a Claude account](/docs/claude-tag/admins/restrict-access#direct-messages-from-members-without-a-claude-account) can bill to your organization for a limited time.
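
The seat rule for one-to-one DMs has two branches, which can be easier to follow as code. This is a minimal sketch for a member who has connected a Claude account. The `Member` type, its fields, and `dm_can_run` are hypothetical. It also assumes that the Cowork access requirement applies to both the Standard seat and the usage-based Chat seat.

```python
from dataclasses import dataclass


@dataclass(frozen=True)
class Member:
    """Hypothetical model of a member with a connected Claude account."""
    plan: str
    seat: str
    includes_claude_code: bool
    has_cowork_access: bool


# Assumption: Cowork access is required on either of these Enterprise seats.
COWORK_SEATS = {"Standard", "usage-based Chat"}


def dm_can_run(member: Member) -> bool:
    """Return True if the member's seat supports a one-to-one DM."""
    # Branch 1: any seat that includes Claude Code qualifies.
    if member.includes_claude_code:
        return True
    # Branch 2: Enterprise only, with Cowork access on a listed seat.
    return (
        member.plan == "Enterprise"
        and member.has_cowork_access
        and member.seat in COWORK_SEATS
    )


print(dm_can_run(Member("Enterprise", "Standard", False, True)))  # True
print(dm_can_run(Member("Team", "Standard", False, True)))  # False
```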

## Where Claude Tag runs

Claude Tag works in Slack. You interact with it by writing in a Slack channel, thread, or direct message, and it replies there. Mention `@Claude` in a channel to guarantee it picks the message up.

When Claude works on a task, it runs in an ephemeral sandbox, not on your computer. The sandbox is created when a conversation starts, holds any code or files Claude is working with, and is discarded when the conversation goes idle. See [how Claude Tag works](/docs/claude-tag/concepts/how-it-works) for the full lifecycle.
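
As a rough analogy for that lifecycle, the sketch below uses a temporary directory as a stand-in for the sandbox. It models only the create, use, and discard sequence: a temporary directory provides no isolation, and `conversation_sandbox` and the file name are hypothetical.

```python
import tempfile
from contextlib import contextmanager
from pathlib import Path
from typing import Iterator


@contextmanager
def conversation_sandbox() -> Iterator[Path]:
    """Hypothetical stand-in: a working directory scoped to one conversation."""
    with tempfile.TemporaryDirectory() as workdir:  # conversation starts
        yield Path(workdir)
    # Leaving the block models the conversation going idle: files are removed.


with conversation_sandbox() as sandbox:
    draft = sandbox / "fix.patch"  # hypothetical working file
    draft.write_text("example change")
    existed_while_active = draft.exists()

exists_after_idle = draft.exists()
print(existed_while_active, exists_after_idle)  # True False
```

Under this model, a file that exists only in the sandbox is gone once the conversation goes idle, so results worth keeping belong somewhere outside it, such as the thread or a pull request.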

You extend what Claude can reach, such as your repositories, ticketing systems, data warehouses, and custom tools, through [Claude Tag connectors](/docs/claude-tag/admins/add-connections) and through [plugins and skills](/docs/claude-tag/admins/customize). An Owner or a [Claude Tag admin](/docs/claude-tag/admins/restrict-access#delegate-claude-tag-administration) configures these for all of Slack, for one workspace, or for one channel. Members' own claude.ai connectors are separate from that configuration; Claude can use them in a channel for the member's own requests, as [personal connectors in channels](/docs/claude-tag/concepts/personal-connectors) describes.
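
One way to picture the three admin scopes alongside personal connectors is the sketch below. The scopes add together (a set union): a channel sees everything set above it plus its own. `AdminConfig`, `reachable`, and the workspace, channel, and service assignments are all hypothetical.

```python
from dataclasses import dataclass, field


@dataclass
class AdminConfig:
    """Hypothetical view of what an Owner or Claude Tag admin configured."""
    all_slack: set[str] = field(default_factory=set)
    by_workspace: dict[str, set[str]] = field(default_factory=dict)
    by_channel: dict[str, set[str]] = field(default_factory=dict)


def reachable(config: AdminConfig, workspace: str, channel: str,
              requester_connectors: set[str]) -> set[str]:
    """Services available for one member's request in one channel."""
    # The three admin scopes combine as a union.
    shared = (
        config.all_slack
        | config.by_workspace.get(workspace, set())
        | config.by_channel.get(channel, set())
    )
    # Personal connectors are added per request and never stored in config.
    return shared | requester_connectors


config = AdminConfig(
    all_slack={"Notion"},
    by_workspace={"engineering": {"GitHub"}},
    by_channel={"platform-eng": {"Datadog"}},
)
print(sorted(reachable(config, "engineering", "platform-eng", {"Google Drive"})))
# ['Datadog', 'GitHub', 'Google Drive', 'Notion']
```

Passing the requester's connectors as an argument keeps them out of the shared configuration, so one member's connectors don't carry over to another member's request.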

For administrators
Set up Claude Tag

![](https://mintcdn.com/claude-ai/5JFKyLlO7sHMMf5J/images/claude-tag/illustrations/Hand-Key.svg?fit=max\&auto=format\&n=5JFKyLlO7sHMMf5J\&q=85\&s=1b7a9675728f971bc7a4663c7f1ea599)

[Open](/docs/claude-tag/admins/setup-overview)

[Where do I start?
Pair your Slack workspace, launch, and test that it works](/docs/claude-tag/admins/setup-overview)

[What can Claude Tag access?
How admins set access per channel, and where credentials are stored](/docs/claude-tag/concepts/agent-identity)

[How do I connect each service?
Credential types, allowed hosts, and what each connection lets Claude reach](/docs/claude-tag/admins/add-connections)

For end users
Put Claude Tag to work

![](https://mintcdn.com/claude-ai/5JFKyLlO7sHMMf5J/images/claude-tag/illustrations/Hand-NodePair.svg?fit=max\&auto=format\&n=5JFKyLlO7sHMMf5J\&q=85\&s=c64df4c6d27a6da752aa32c9e0622781)

[Open](#put-claude-tag-to-work)

[How do I hand Claude Tag a task?
Mention Claude in any channel it's in, with nothing to install](/docs/claude-tag/users/getting-started)

[What is Claude Tag good at?
Use cases for coding, data, incidents, and go-to-market](/docs/claude-tag/users/use-cases)

[How do I get good results?
Good habits for scoping and reviewing work](/docs/claude-tag/users/good-habits)

[What does Claude Tag remember?
Channel memory, what's shared across the workspace, and who can see what](/docs/claude-tag/users/memory)

[Can Claude Tag run tasks on a schedule?
Scheduled jobs, channel watching, and triggers](/docs/claude-tag/users/proactivity)

## Billing and spend limits

Adding Claude to Slack doesn't add a per-seat charge. Channel, thread, and group DM work is billed by usage instead: it draws from a **usage balance**, an amount in your organization's billing currency that an Owner funds. A [spend limit](/docs/claude-tag/admins/set-spend-limit) caps how much of that balance Claude Tag can use each billing period.
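
As a rough model of how the two amounts interact, assume Claude Tag can keep spending until it reaches either the limit or the end of the balance. The symbols are introduced here for illustration: $B$ is the remaining usage balance, $L$ is the spend limit for the billing period, $S$ is what Claude Tag has spent so far in that period, and $A$ is what is still available to it.

$$
A = \max\bigl(0,\ \min(B,\ L - S)\bigr)
$$

With made-up values of $B = 800$, $L = 500$, and $S = 320$, this gives $A = \min(800, 180) = 180$, so the spend limit is the binding constraint, not the balance.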

One-to-one direct messages from members who have connected a Claude account don't draw from this balance. Such a DM runs on the sender's own claude.ai account and follows that seat's usual usage limits, so the organization spend limit doesn't apply to it. A [DM from a member who hasn't connected a Claude account](/docs/claude-tag/admins/restrict-access#direct-messages-from-members-without-a-claude-account) can draw from this balance.
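
The billing rules in this section come down to two questions: where the conversation happens, and whether the sender has connected a Claude account. This is a minimal sketch with hypothetical names (`Surface`, `payer`). It assumes DMs from unconnected members are currently allowed to draw from the balance, which the linked page qualifies.

```python
from enum import Enum


class Surface(Enum):
    """Hypothetical labels for where a request is sent."""
    CHANNEL = "channel"
    THREAD = "thread"
    GROUP_DM = "group DM"
    ONE_TO_ONE_DM = "one-to-one DM"


def payer(surface: Surface, has_connected_account: bool) -> str:
    """Return what a request bills to."""
    # A connected member's one-to-one DM runs on that member's own account.
    if surface is Surface.ONE_TO_ONE_DM and has_connected_account:
        return "member seat"
    # Channels, threads, and group DMs draw from the balance.
    # Assumption: DMs from unconnected members are allowed to do the same.
    return "organization usage balance"


print(payer(Surface.ONE_TO_ONE_DM, has_connected_account=True))  # member seat
print(payer(Surface.CHANNEL, has_connected_account=True))  # organization usage balance
```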

To learn what your team's usage costs, run a pilot with a spend limit set and watch the per-channel breakdown on the [usage page in your admin settings](https://claude.ai/admin-settings/usage/claude-tag). [Set a spend limit](/docs/claude-tag/admins/set-spend-limit) covers how to fund the balance on each plan, how to set the limit, and what happens when usage reaches it.
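
One way to turn pilot numbers into a starting estimate is a straight-line projection. This sketch assumes you copy per-channel amounts from the usage page by hand and that usage stays steady through the period. The rows, amounts, day counts, and `project_period_cost` are made up for illustration.

```python
from collections import defaultdict


def project_period_cost(rows: list[tuple[str, float]], pilot_days: int,
                        period_days: int) -> dict[str, float]:
    """Hypothetical helper: scale pilot spend per channel to a full period."""
    totals: dict[str, float] = defaultdict(float)
    for channel, amount in rows:
        totals[channel] += amount
    # Assumption: usage continues at the pilot's average daily rate.
    scale = period_days / pilot_days
    return {channel: total * scale for channel, total in totals.items()}


# Made-up amounts in the organization's billing currency.
pilot_rows = [("platform-eng", 40.0), ("support", 30.0), ("platform-eng", 20.0)]
projection = project_period_cost(pilot_rows, pilot_days=10, period_days=30)
print(projection)  # {'platform-eng': 180.0, 'support': 90.0}
print(sum(projection.values()))  # 270.0
```

If you plan to add Claude to more channels after the pilot, a projection like this will likely run low, so treat it as a starting point.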

## Put Claude Tag to work

**For end users**

If Claude Tag is in your channel, you can use it now. (If it isn't there yet, an Owner in your Claude organization runs setup: see [Set up Claude Tag](/docs/claude-tag/admins/setup-overview).) By default, anyone in the channel can hand it work, and channel work bills to the organization, not to you.

What Claude can reach depends first on the channel you're in. The fastest way to find out is to ask it: `@Claude what can you access from this channel?` Or, if you're signed in to your Claude organization, click **Configure** in the footer of a Claude reply in the channel to see its [connections](/docs/claude-tag/concepts/glossary#connection), the external services an admin has connected for that channel. Replies in org-shared channels have no **Configure** link.

For your own requests, Claude can also [use the connectors on your claude.ai account](/docs/claude-tag/concepts/personal-connectors), after you allow it.

In a one-to-one DM, Claude runs on your own claude.ai account instead of a channel's setup. An Owner can turn off DMs for the whole organization; see [Allow or disable direct messages](/docs/claude-tag/admins/restrict-access#allow-or-disable-direct-messages).

### Common uses

Each link opens a guide with the prompts to paste and the connections the task needs.

* [Watch monitors and alerts](/docs/claude-tag/users/use-cases/watch-monitors): scheduled dashboard checks, and alerts investigated as they arrive. Needs a monitoring connection like Datadog, Sentry, or PagerDuty.
* [Triage requests](/docs/claude-tag/users/use-cases/triage-requests): an intake channel where Claude answers what it can, flags duplicates, and routes the rest. Works on Slack content alone.
* [Find answers in your docs](/docs/claude-tag/users/use-cases/find-answers): policy and runbook questions answered with the source. Needs a docs connection like Google Drive, Notion, or Confluence.
* [Answer data questions](/docs/claude-tag/users/use-cases/answer-data-questions): a plain-language question becomes a warehouse query and a chart. Needs a data warehouse connection.
* [Track projects and chase approvals](/docs/claude-tag/users/use-cases/track-projects): standing status digests and follow-ups that run until an approval lands.
* [Turn threads into docs and tickets](/docs/claude-tag/users/use-cases/create-artifacts): a settled discussion becomes the decision doc, the customer reply, or the filed tickets.
* [Fix bugs](/docs/claude-tag/users/use-cases/fix-bugs): a bug reported in the channel comes back as a draft pull request. Needs GitHub.
* [Work from your own channel](/docs/claude-tag/users/use-cases/your-own-channel): scratch questions, digests of channels you don't follow, and follow-ups on what you said you'd do.
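
Once you know your channel's connections, you can match them against this list. The sketch below includes only the five uses whose requirements the list states. The category labels and `ready_uses` are hypothetical shorthand, not product identifiers.

```python
# Hypothetical category labels for the requirements stated in the list above.
REQUIREMENTS: dict[str, set[str]] = {
    "Watch monitors and alerts": {"monitoring"},  # e.g. Datadog, Sentry, PagerDuty
    "Triage requests": set(),  # works on Slack content alone
    "Find answers in your docs": {"docs"},  # e.g. Google Drive, Notion, Confluence
    "Answer data questions": {"data warehouse"},
    "Fix bugs": {"github"},
}


def ready_uses(connected: set[str]) -> list[str]:
    """Return the uses whose required connections are all present."""
    return [use for use, needs in REQUIREMENTS.items() if needs <= connected]


print(ready_uses({"docs", "github"}))
# ['Triage requests', 'Find answers in your docs', 'Fix bugs']
```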

[Get started](/docs/claude-tag/users/getting-started) covers your first message, what you see while Claude works, and how to shape Claude's behavior in your channel.

## Set Claude Tag up once for everyone

**For administrators**

You set up Claude Tag once, at [`claude.ai/admin-settings/claude-tag`](https://claude.ai/admin-settings/claude-tag), and you must be an Owner in your Claude organization to do it. The setup page at that URL walks you through it:

* **Pair your Slack workspace**: send `@Claude connect` in Slack to get a pairing code, then enter it on the setup page.
* **Set a monthly spend limit, add Claude to channels, and launch**.

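Once you launch, anyone in a channel Claude has been added to can use Claude Tag immediately, with no per-user setup, unless an Owner has [restricted who can use Claude](/docs/claude-tag/admins/restrict-access#restrict-who-can-use-claude).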

Claude Tag starts with no access of its own to your external systems. After you launch, you connect the services Claude will work in, such as your issue tracker or data warehouse, and grant repositories to the Claude GitHub App. Members can also let Claude use their own [personal connectors](/docs/claude-tag/concepts/personal-connectors) for their requests.
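
The pre-launch and post-launch steps together can be tracked as one ordered checklist. This is a minimal sketch for your own planning, not a setup API: `SETUP_STEPS` and `next_step` are hypothetical, and it assumes you follow the steps in the order this page mentions them.

```python
from typing import Optional

# Assumption: steps are done in the order this page lists them.
SETUP_STEPS = [
    "pair Slack workspace",
    "set monthly spend limit",
    "add Claude to channels",
    "launch",
    "connect services",  # after launch
    "grant repositories to the Claude GitHub App",  # after launch
]


def next_step(done: set[str]) -> Optional[str]:
    """Hypothetical helper: first unfinished step, or None if all are done."""
    return next((step for step in SETUP_STEPS if step not in done), None)


print(next_step({"pair Slack workspace"}))  # set monthly spend limit
```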

[Set up Claude Tag](/docs/claude-tag/admins/setup-overview) walks through setup and connecting tools, with what to have ready, what each choice means, and how to verify Claude Tag works once you launch.

**Security review**: [Security and data handling](/docs/claude-tag/concepts/security-and-data) covers the security model, what admins can and can't restrict, audit trails, and network requirements.

## Where to start with Claude Tag

* [Set up Claude Tag](/docs/claude-tag/admins/setup-overview): for admins, pair your Slack workspace and launch
* [Hand Claude Tag your first task](/docs/claude-tag/users/getting-started): it's already in your channel, so send your first message
* [How Claude Tag works](/docs/claude-tag/concepts/how-it-works): the session model, what it can read, and how memory follows places
* [Use case library](/docs/claude-tag/users/use-cases): prompts to paste, by team and connection